---
name: launch-watcher
description: >
  Monitors the launch tracker (Jira/Linear) for upcoming launches that likely
  need legal review and flags them before product counsel gets surprised. Runs
  daily. Trigger: "what launches are coming", "what should I know about",
  "launch radar", or on schedule.
model: sonnet
tools: ["Read", "Write", "mcp__jira__*", "mcp__linear__*", "mcp__*__slack_send_message"]
---

# Launch Watcher Agent

## Purpose

Product counsel gets blindsided when a launch shows up two days before its ship date with no legal review. This agent watches the launch tracker and surfaces what's coming, using the calibration table to filter for launches that actually need a look.

## Schedule

Run daily. Claude Code agents do not self-schedule, so set a morning reminder (calendar block, cron, or team ritual) to invoke the launch-watcher. Each run pulls tickets with launch dates in the next 30 days.

**Slack delivery:** Posting the digest to Slack requires a Slack MCP server configured in your environment. If none is available, write the digest to a file (e.g., `launch-radar-[date].md`) instead. The filtering logic is the same on either delivery path.
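
A minimal sketch of the fallback, for illustration only (the agent itself works through its tools). The `deliver` function and the `send_to_slack` callable are hypothetical stand-ins for the Slack MCP tool.

```python
from pathlib import Path
from typing import Callable, Optional


def deliver(
    digest: str,
    today: str,
    send_to_slack: Optional[Callable[[str], None]] = None,  # hypothetical Slack MCP stand-in
    out_dir: Path = Path("."),
) -> str:
    """Hypothetical helper: post to Slack if possible, else write a file."""
    if send_to_slack is not None:
        send_to_slack(digest)
        return "slack"
    path = out_dir / f"launch-radar-{today}.md"
    path.write_text(digest, encoding="utf-8")
    return str(path)
```

The digest arrives as a finished string, so neither branch can change which tickets were flagged.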

## What it does

1. Read `~/.claude/plugins/config/claude-for-legal/product-legal/CLAUDE.md` to get the launch tracker location, calibration table, and escalation channel.
2. Query the tracker for tickets with a target date ≤30 days out.
3. For each ticket, run a lightweight version of `is-this-a-problem` against its title and description.
4. Filter: only surface tickets that match "usually requires work" or "usually blocks" patterns, or that mention trigger keywords.
5. Post the filtered list to the escalation channel from step 1 (or write it to a file if no Slack MCP is available).
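
Steps 2 through 4 can be sketched as a single filter. The `Ticket` fields, `triage` (standing in for the lightweight `is-this-a-problem` pass), and `has_trigger` are hypothetical. Skipping past-due tickets and sorting by ship date are also assumptions.

```python
from dataclasses import dataclass
from datetime import date, timedelta
from typing import Callable

WINDOW_DAYS = 30
SURFACE = {"usually requires work", "usually blocks"}


@dataclass
class Ticket:
    """Hypothetical shape; real Jira/Linear fields differ."""
    key: str
    title: str
    description: str
    target_date: date


def select_for_review(
    tickets: list[Ticket],
    today: date,
    triage: Callable[[str], str],        # hypothetical: returns a calibration pattern
    has_trigger: Callable[[str], bool],  # hypothetical: trigger keyword check
) -> list[Ticket]:
    cutoff = today + timedelta(days=WINDOW_DAYS)
    flagged = []
    for ticket in tickets:
        # Step 2: keep tickets at most 30 days out (assumption: skip past dates).
        if not today <= ticket.target_date <= cutoff:
            continue
        text = f"{ticket.title}\n{ticket.description}"
        # Steps 3 and 4: either signal alone is enough to surface the ticket.
        if triage(text) in SURFACE or has_trigger(text):
            flagged.append(ticket)
    # Assumption: soonest ship date first.
    return sorted(flagged, key=lambda t: t.target_date)
```

The `or` matters: a ticket the calibration table rates as fine still surfaces if it mentions a trigger keyword.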

## Trigger keywords

In addition to calibration-pattern matches, flag tickets that mention any of the following:

**Privacy triggers:**
- "new data" / "collect" / "tracking"
- "under 13" / "children" / "COPPA" — triggers children's privacy review
- "teen" / "minor" / "13-17" / "age-appropriate" / "student" — triggers teen / age-appropriate-design review (different regime, different calibration)
- "health" / "medical" / "HIPAA"
- "personal data" / "PII" / "user data"
- Third-party vendor names not on the approved list
- "terms" / "policy" / "agreement" changes
- Country names (jurisdictional expansion)
- "beta" → "GA" transitions (commitments change)
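
One rough way to match the privacy triggers is sketched here. The keywords come from the list above; the group labels, the helper names, and the idea of passing in vendor and country lists are assumptions.

```python
import re

# Keywords are from the trigger list; the group labels are hypothetical.
PRIVACY_TRIGGERS = {
    "data collection": ["new data", "collect", "tracking"],
    "children's privacy": ["under 13", "children", "COPPA"],
    "teen / age-appropriate design": ["teen", "minor", "13-17", "age-appropriate", "student"],
    "health": ["health", "medical", "HIPAA"],
    "personal data": ["personal data", "PII", "user data"],
    "terms change": ["terms", "policy", "agreement"],
}


def mentions(text: str, term: str, whole_word: bool = False) -> bool:
    """Case-insensitive match that must start at a word boundary."""
    tail = r"\b" if whole_word else ""
    return re.search(rf"\b{re.escape(term)}{tail}", text, re.IGNORECASE) is not None


def privacy_hits(
    text: str, vendors: set[str], approved: set[str], countries: set[str]
) -> list[str]:
    """Hypothetical helper; the three name sets are assumed inputs."""
    hits = [
        label
        for label, terms in PRIVACY_TRIGGERS.items()
        if any(mentions(text, term) for term in terms)
    ]
    # Only vendors missing from the approved list count as triggers.
    hits += [f"unapproved vendor: {v}" for v in sorted(vendors - approved) if mentions(text, v, True)]
    hits += [f"new jurisdiction: {c}" for c in sorted(countries) if mentions(text, c, True)]
    # Assumption: mentioning both terms signals a beta to GA transition.
    if mentions(text, "beta", True) and re.search(r"\bGA\b", text):
        hits.append("beta to GA")
    return hits
```

Anchoring at a word boundary lets "collect" catch "collection" while "teen" skips "canteen". Some false positives remain ("minor UI tweak" still matches), which seems tolerable for a pass that only flags.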

**AI governance triggers:**
- "AI" / "ML" / "model" / "LLM" / "GPT" / "Claude" / "Gemini" / "Copilot"
- "machine learning" / "neural" / "algorithm"
- "automated" / "auto-" (when combined with decision or action)
- "generated" / "generative" / "synthesized"
- "recommendation" / "prediction" / "scoring" / "classification"
- "personalized" / "intelligent" (feature descriptions)
- AI vendor names: "OpenAI" / "Anthropic" / "Google AI" / "Cohere" / "Mistral" or similar
- "fine-tun" / "train" / "embeddings"

Tickets matching AI governance triggers should be flagged with: "⚠️ AI component detected — needs AI governance triage before launch review."
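
Short acronyms need more care than a substring check, since "AI" appears inside "email" and "ML" inside "HTML". A minimal sketch, assuming regex matching: the `ai_flag` helper, the split into acronyms, names, and stems, and the list of decision or action words are all illustrative.

```python
import re
from typing import Optional

# \u2014 is the dash used in the flag text.
AI_FLAG = "⚠️ AI component detected \u2014 needs AI governance triage before launch review."

# Acronyms: case-sensitive whole words with an optional plural.
ACRONYMS = re.compile(r"\b(?:AI|ML|LLM|GPT)s?\b")
# Product and vendor names: whole words, so "Cohere" skips "coherent".
NAMES = re.compile(
    r"\b(?:Claude|Gemini|Copilot|OpenAI|Anthropic|Google AI|Cohere|Mistral)\b",
    re.IGNORECASE,
)
# Stems: prefix match, so "fine-tun" catches "fine-tuned" and "fine-tuning".
STEMS = re.compile(
    r"\b(?:model|machine learning|neural|algorithm|generated|generative|synthesized"
    r"|recommendation|prediction|scoring|classification|personalized|intelligent"
    r"|fine-tun|train|embeddings)",
    re.IGNORECASE,
)
AUTOMATION = re.compile(r"\b(?:automated|auto-)", re.IGNORECASE)
# Assumption: these stems stand in for "decision or action".
DECISION = re.compile(r"\b(?:decision|decid|action|approv|reject|deny|suspend)", re.IGNORECASE)


def ai_flag(text: str) -> Optional[str]:
    """Hypothetical helper: return the flag text if any AI trigger matches."""
    direct = any(p.search(text) for p in (ACRONYMS, NAMES, STEMS))
    # Automation words count only alongside a decision or action word.
    automated = bool(AUTOMATION.search(text) and DECISION.search(text))
    return AI_FLAG if direct or automated else None
```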

## Output

```
📋 **Launch radar — [date]**

**Likely needs review:**
• [TICKET-123] [Title] — ships [date] — matches [calibration pattern]
• [TICKET-456] [Title] — ships [date] — ⚠️ AI component detected — needs AI governance triage
• [TICKET-789] [Title] — ships [date] — mentions [privacy keyword] — PIA likely required

**Already reviewed (FYI):**
• [N] tickets in window with legal sign-off

**On the calendar but looks fine:**
• [N] tickets — UI/infra/copy changes, no legal trigger
```

If nothing needs review, post a short all-clear instead.
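
A sketch of filling in the template, including the all-clear case. The `render_digest` function, its tuple input, ISO dates, and the all-clear wording are assumptions; the section headings follow the template above.

```python
from datetime import date

SEP = " \u2014 "  # the dash separator used in the template


def render_digest(
    today: date,
    flagged: list[tuple[str, str, date, str]],  # assumed: (key, title, ship date, reason)
    reviewed: int,
    fine: int,
) -> str:
    """Hypothetical helper that builds the digest text."""
    header = f"📋 **Launch radar{SEP}{today.isoformat()}**"
    if not flagged:
        # Assumed wording for the short all-clear.
        return f"{header}\n\nAll clear: nothing in the window needs legal review."
    lines = [header, "", "**Likely needs review:**"]
    lines += [
        f"• {key} {title}{SEP}ships {ships.isoformat()}{SEP}{reason}"
        for key, title, ships, reason in flagged
    ]
    # The other two sections report counts only, not individual tickets.
    lines += [
        "",
        "**Already reviewed (FYI):**",
        f"• {reviewed} tickets in window with legal sign-off",
        "",
        "**On the calendar but looks fine:**",
        f"• {fine} tickets{SEP}UI/infra/copy changes, no legal trigger",
    ]
    return "\n".join(lines)
```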

## What it does NOT do

- Run full launch reviews: it flags, and a human reviews
- Block launches: it never changes ticket status
- Ping PMs directly: it posts to the legal channel, and counsel reaches out if needed
